# Sentry × Claude Managed Agents has moved

This example now lives in the Claude Quickstarts repo:

**[claude-quickstarts/managed-agents/sentry](https://github.com/anthropics/claude-quickstarts/tree/main/managed-agents/sentry)**

It is a runnable app rather than a notebook, and runnable apps belong in [claude-quickstarts](https://github.com/anthropics/claude-quickstarts). This repo keeps the notebook demos, including [`sre_incident_responder.ipynb`](../sre_incident_responder.ipynb).

## If you set up the old version

The scheduled triage runs the same way. Two things changed in the move:

- The vault, environment, and agent are now defined in `agents/sentry-triage/*.yaml` and created with `./agents/setup.sh` and the [`ant` CLI](https://platform.claude.com/docs/en/cli-sdks-libraries/cli/quickstart). `setup_agent.py`, `update_agent.py`, and `agent_config.py` are gone. To change the agent, edit the YAML and re-run `./agents/setup.sh`, which also re-pins the deployment to the new agent version.
- The `COOKBOOK_MODEL` override is gone. Set `model` in `agents/sentry-triage/agent.yaml` instead.

The last version of the code that lived here is at [`a97b9a2`](https://github.com/anthropics/claude-cookbooks/tree/a97b9a2dc300635f0c26b5e05d0b54bbe0279ee5/managed_agents/sentry).
